# Prerequisites

When asked to set up the folder/repository, make sure the prerequisites listed in the README.md are met (Node >=22 installed, `ant` CLI installed, Docker installed, `ANTHROPIC_API_KEY` set in the environment). Do not deploy the resources yet.
Offer to install any missing prerequisites for the user (if Docker is missing, point them to its installation website instead).
Kick off `docker build -t cwc-pptx-render .` in a subagent as early as possible so the Docker image is pre-built.
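
The prerequisite check can be sketched as a small function. This is a minimal sketch, not part of the repository: `missingPrerequisites` and `isOnPath` are hypothetical names, and it assumes the executables are called `ant` and `docker`.

```typescript
// Hypothetical helper: returns the prerequisites that are not met.
export function missingPrerequisites(
  nodeVersion: string,
  isOnPath: (command: string) => boolean, // hypothetical PATH lookup
  env: Record<string, string | undefined>,
): string[] {
  const missing: string[] = [];
  // Accepts both "22.3.0" and "v22.3.0"; an unparsable version counts as missing.
  const major = parseInt(nodeVersion.replace(/^v/, ""), 10);
  if (!(major >= 22)) missing.push("Node >=22");
  // Assumption: the executables are named `ant` and `docker`.
  if (!isOnPath("ant")) missing.push("ant CLI");
  if (!isOnPath("docker")) missing.push("Docker");
  // An unset or empty key both count as missing.
  if (!env["ANTHROPIC_API_KEY"]) missing.push("ANTHROPIC_API_KEY");
  return missing;
}
```

In Node, you could pass `process.versions.node` and `process.env`, and back `isOnPath` with the exit status of `command -v` run in a POSIX shell.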

Write the `ANTHROPIC_API_KEY` from your environment into a `.env` file as a backup (in case your terminal gets reopened and loses it). If the `.env` file already exists and contains a key, do not overwrite it.
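
One way to express the "never overwrite an existing key" rule, as a minimal sketch: `withApiKey` is a hypothetical name, and it assumes `.env` uses plain `NAME=value` lines.

```typescript
// Hypothetical helper: returns the new contents of `.env`.
// Assumption: the file uses plain `NAME=value` lines.
export function withApiKey(envFile: string, apiKey: string): string {
  // Keep the file unchanged if it already holds a non-empty key.
  if (/^ANTHROPIC_API_KEY=\S/m.test(envFile)) return envFile;
  // Start a new line if the file does not already end with one.
  const separator = envFile === "" || envFile.endsWith("\n") ? "" : "\n";
  return `${envFile}${separator}ANTHROPIC_API_KEY=${apiKey}\n`;
}
```

Pass an empty string when `.env` does not exist yet. Appending rather than rewriting keeps any other entries in the file intact.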

# Repository structure

Assume you're at the workshop unless told otherwise.

- `resources/` contains the agent and environment definitions. Make all changes to the agent here.
- `solutions/` contains **solutions** for evolved agent definitions. Do not reference these unless explicitly asked. If asked, do not deploy these agents directly; copy the system prompt changes over to `resources/agent.yaml` and iterate on that agent.
- `src/eval-runner.ts` is the eval runner. It should not be modified during the workshop.
- `src/graders.ts` is where the eval graders live. Add more graders here when asked.
- `src/graders/...` contains the **solutions** for the graders. Don't import these unless asked to; default to adding new graders to `graders.ts`. At some point you may be asked to import the predefined graders so that everyone works from the same base.

# YAML resources

When asked to set up the agent resources, create them by piping their YAML files to the `ant` CLI:

```
ant beta:agents create < ./resources/agent.yaml
```

Then take the `id` (and, for the agent, the `version`) from the output and insert them as extra keys at the top of the YAML file:

```diff
+ id: agent_abc123...
+ version: 1
  name: workshop-pptx-01-polish
```

Additionally, update `AGENT_ID` and `ENVIRONMENT_ID` in `src/create-slides.ts` to the newly created IDs.

Follow the same steps for `workshop-pptx.environment.yaml`, but insert only the `id` (environments are not versioned).
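
The YAML edit for both resource types can be sketched as a text transformation. `prependResourceKeys` is a hypothetical name, and the sketch assumes the file has no `id` or `version` key yet and does not start with a `---` document marker.

```typescript
// Hypothetical helper: puts `id` (and optionally `version`) above the existing keys.
// Assumption: no `id`/`version` key yet and no leading `---` marker.
export function prependResourceKeys(
  yaml: string,
  id: string,
  version?: number, // agents only; environments are not versioned
): string {
  const newKeys = [`id: ${id}`];
  if (version !== undefined) newKeys.push(`version: ${version}`);
  return `${newKeys.join("\n")}\n${yaml}`;
}
```

Editing the text directly, instead of parsing and re-serializing the YAML, leaves the comments and formatting of the rest of the file untouched.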

When asked to update a resource, pipe its YAML file into the `update` command:

```
ant beta:agents update < ./resources/agent.yaml
```

Afterwards, set `version` in the YAML file to the new version from the response:

```diff
  id: agent_abc123...
- version: 1
+ version: 2
  name: workshop-pptx-01-polish
```
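
A minimal sketch of that version bump, assuming `version` is an unindented top-level key on its own line; `setVersion` is a hypothetical name.

```typescript
// Hypothetical helper: replaces the first unindented `version:` line.
// Assumption: `version` is a top-level key on its own line.
export function setVersion(yaml: string, version: number): string {
  const versionLine = /^version:.*$/m;
  if (!versionLine.test(yaml)) {
    throw new Error("No top-level `version` key found");
  }
  return yaml.replace(versionLine, `version: ${version}`);
}
```

The new number is passed in rather than computed as the old value plus one, so the file always matches what the response reported.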

# Troubleshooting

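If a resource suddenly returns a 404, you were probably started in a different terminal, which may not have the same `ANTHROPIC_API_KEY` set.
Load the `ANTHROPIC_API_KEY` from the `.env` file (in a POSIX shell, for example, with `set -a; . ./.env; set +a`).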

# Git operations

DO NOT COMMIT ANYTHING UNLESS EXPLICITLY ASKED BY THE USER.

# TypeScript Code Style

- Never add an explicit type guard signature to predicates like `.filter((x): x is Foo => x !== null)`. TypeScript 5.5 and later infer these type guards, so `.filter((x) => x !== null)` is enough. It is also more type safe, because the compiler does not check that a hand-written guard matches the function body.
- Don't use `export default`; always use named exports.
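
A small sketch that follows both rules, assuming TypeScript 5.5 or newer; `titles` and `upperTitles` are hypothetical names.

```typescript
// Hypothetical sample data containing a null entry.
const titles: (string | null)[] = ["intro", null, "summary"];

// Named export. Assumption: TypeScript >= 5.5, which infers the callback
// as `x is string`, so `filter` returns `string[]` and `map` needs no cast.
export const upperTitles = titles
  .filter((x) => x !== null)
  .map((x) => x.toUpperCase());
```

By contrast, a mistaken explicit guard such as `(x): x is string => x !== undefined` would still compile, let the `null` through, and fail at runtime on `toUpperCase()`.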

# License headers

All `.ts` files need to have this license header at the top:

```
// Copyright 2026 Anthropic PBC
// SPDX-License-Identifier: Apache-2.0
```
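
A minimal sketch for adding the header only where it is missing. `LICENSE_HEADER` and `ensureLicenseHeader` are hypothetical names, and it assumes LF line endings and no shebang line.

```typescript
// Copyright 2026 Anthropic PBC
// SPDX-License-Identifier: Apache-2.0

// Hypothetical constant holding the required header text.
export const LICENSE_HEADER =
  "// Copyright 2026 Anthropic PBC\n// SPDX-License-Identifier: Apache-2.0\n";

// Hypothetical helper: prepends the header plus a blank line if it is absent.
// Assumption: LF line endings and no shebang on the first line.
export function ensureLicenseHeader(source: string): string {
  return source.startsWith(LICENSE_HEADER)
    ? source
    : `${LICENSE_HEADER}\n${source}`;
}
```

Running it twice on the same file gives the same result as running it once.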
