<!-- Copyright 2026 Anthropic PBC -->
<!-- SPDX-License-Identifier: Apache-2.0 -->

> **Workshop materials. Not maintained and not accepting contributions.**

# Eval-Driven Agent Development

A hands-on workshop: build an eval for a Claude Managed Agent that generates
slide decks, then iterate on the agent against that eval and see what it reveals.

## Requirements

| Tool | Version | Install |
|---|---|---|
| **Node.js** | >=22 | <https://nodejs.org> or `brew install node` |
| **`ant` CLI** | >=1.6.0 | `brew install anthropics/tap/ant` (macOS); see [docs](https://platform.claude.com/docs/en/api/sdks/cli) for Linux/Windows |
| **Docker** | any recent | <https://www.docker.com/products/docker-desktop/> or OrbStack |
| **Anthropic API key** | — | Get one from <https://platform.claude.com/settings/keys> |

## Setup

```bash
# 1. Clone and install
git clone <REPO_URL>
cd eval-driven-agent-development
npm install

# 2. Authenticate
export ANTHROPIC_API_KEY=sk-ant-...

# 3. Build the render image (LibreOffice in a container, used by the grader)
docker build -t cwc-pptx-render .
```

Check your install:

```bash
node --version    # should be v22.x or higher
ant --version
docker ps         # should not error (confirms the Docker daemon is reachable)
```
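The checks above can be scripted so that the version minimums from the
requirements table are compared for you. This is a minimal sketch, not part of
the repo: `version_ge`, `first_version`, and `preflight` are hypothetical
helper names, and it assumes `ant --version` prints a dotted version number
somewhere in its output.

```bash
# Hypothetical helper: succeeds when dotted version $1 >= dotted version $2.
# Compares up to three numeric fields; missing fields count as 0.
version_ge() {
  awk -v have="$1" -v need="$2" 'BEGIN {
    split(have, h, "."); split(need, n, ".")
    for (i = 1; i <= 3; i++) {
      if (h[i] + 0 > n[i] + 0) exit 0
      if (h[i] + 0 < n[i] + 0) exit 1
    }
    exit 0
  }'
}

# Hypothetical helper: prints the first dotted version number found on stdin.
first_version() {
  grep -Eo '[0-9]+(\.[0-9]+)+' | head -n 1
}

# Hypothetical helper: prints each unmet requirement, returns 1 if any failed.
preflight() {
  local failed=0
  version_ge "$(node --version 2>/dev/null | first_version)" 22 ||
    { echo "need Node.js >=22"; failed=1; }
  # Assumption: `ant --version` output contains a dotted version number.
  version_ge "$(ant --version 2>/dev/null | first_version)" 1.6.0 ||
    { echo "need ant >=1.6.0"; failed=1; }
  [ -n "${ANTHROPIC_API_KEY:-}" ] ||
    { echo "ANTHROPIC_API_KEY is not set"; failed=1; }
  # Fails if Docker is not running or the render image has not been built.
  docker image inspect cwc-pptx-render >/dev/null 2>&1 ||
    { echo "render image cwc-pptx-render not found"; failed=1; }
  return "$failed"
}
```

Save it to a file, `source` that file, and run `preflight`; no output means
every check passed. Fields are compared as numbers because a plain string
comparison would rank `1.10.0` below `1.6.0`.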

## Running it

The presenter will walk you through these in order, but for reference:

```bash
# Create the cloud environment and agent from YAML, then paste the IDs
# into src/create-slides.ts (ENVIRONMENT_ID, AGENT_ID, WORKSPACE_ID)
ant beta:environments create < resources/workshop-pptx.environment.yaml
ant beta:agents create        < resources/agent.yaml

# Run the agent on one task, or on every task with --all
npm run create-slides -- technology
npm run create-slides -- --all

# Render the resulting deck to per-slide JPGs
npm run render -- technology

# Grade one task, or every task with --all (programmatic checks + LLM judge)
npm run eval -- technology
npm run eval -- --all

# On the first run, pass --baseline to record the scores as the baseline;
# later runs show deltas against it
npm run eval -- --all --baseline

# To show the stored baseline eval results again at any point:
npm run show-baseline
```
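Each iteration on the agent repeats the same generate, render, grade sequence,
so it can help to chain those commands. A minimal sketch, running them in the
order shown above; `run_tasks` is a hypothetical
helper, not an npm script in this repo.

```bash
# Hypothetical helper: generate, render, and grade each task named in "$@".
run_tasks() {
  local task
  for task in "$@"; do
    # Stop at the first failing step and skip any remaining tasks.
    npm run create-slides -- "$task" &&
      npm run render -- "$task" &&
      npm run eval -- "$task" || return 1
  done
}
```

For example, `run_tasks technology` runs all three steps for that task.
Stopping on the first failure avoids grading output left in `runs/` by an
earlier round.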

## Repo layout

```
resources/
  workshop-pptx.environment.yaml   cloud env definition
  agents/00-naive.agent.yaml       baseline agent (and 01-04 for each round)
src/
  create-slides.ts                 starts a Claude Managed Agent session, downloads the pptx
  render.ts                        pptx → JPGs via local Docker
  parse-pptx.ts                    pptx → structural metrics
  graders.ts                       declarative grader definitions (the eval rubric)
  eval-runner.ts                   the harness: runs every grader on every task
tasks.json                         the 5 task prompts (the test set)
runs/                              outputs land here per task
```
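To get a feel for how a structural metric can feed a programmatic check, note
that a `.pptx` file is a ZIP archive of XML parts. The sketch below counts
slides and applies a pass/fail threshold. It is an illustration, not the logic
in `parse-pptx.ts` or `graders.ts`: `count_slides` and `check_min_slides` are
hypothetical names, and it assumes slides follow the usual
`ppt/slides/slideN.xml` naming convention.

```bash
# Hypothetical metric: number of slide parts in the pptx at path $1.
# Assumption: slide parts are named ppt/slides/slideN.xml.
count_slides() {
  # `unzip -Z1` lists entry names, one per line. grep -c prints 0 but exits
  # non-zero when nothing matches, so `|| true` keeps that from being an error.
  unzip -Z1 "$1" | { grep -Ec '^ppt/slides/slide[0-9]+\.xml$' || true; }
}

# Hypothetical check: PASS when the deck at $1 has at least $2 slides.
check_min_slides() {
  if [ "$(count_slides "$1")" -ge "$2" ]; then
    echo PASS
  else
    echo FAIL
  fi
}
```

Point it at a generated deck, for example
`check_min_slides runs/technology/deck.pptx 5` (the file name and threshold
here are hypothetical). The anchored pattern leaves out layouts and the
`_rels` entries stored alongside each slide.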
